---
name: portfolio-rebalance-review
description: >-
  Run a portfolio review for a client or household — performance pulled from the connected portfolio platform (Orion Connect, Addepar or Envestnet/Tamarac), holdings and tax lots from the custodian (Schwab), allocation drift analysis vs. IPS or model portfolio, model-portfolio mapping, rebalance preparation with tax-aware rebalance opportunities to consider, and a rebalance rationale memo for the compliance file. Triggers on "portfolio review", "/portfolio-rebalance-review", "drift analysis", "rebalance [client]", "how is [client]'s portfolio positioned", "rebalance rationale", or "map [client] to a model".
---

# Portfolio Rebalance Review

Review a client portfolio end to end: performance → drift → analytics → model mapping → rebalance prep → rebalance rationale memo, with a current-against-proposed comparison when the advisor asks for one.

Handle client data the way @${CLAUDE_PLUGIN_ROOT}/partials/rules/client-data.md says.

## Inputs

Required: **client/household name**. Optional: which accounts to include, the model portfolio or IPS targets (if not on file), and whether the advisor wants analysis only or a full rebalance prep.

Once you have the household, say up front that the review can take a few minutes as portfolio data moves through the steps. Don't ask whether to proceed: invoking the skill is already the go-ahead to run the review. In the same message, say which systems you'll be pulling from and **which relevant ones aren't connected**, with a one-line offer to connect one. Those are the systems you looked for and found no tools for (Step 1), never the ones the advisor says aren't connected. The offer never blocks: make it and carry on with the best pass the connected systems allow. If the advisor has already said they don't have a given provider, don't raise it again.

**Take the advisor's grain literally.** A household and a single account are both valid subjects. Which one an advisor works at is set by their firm, because firms differ on whether compliance and risk tolerance are judged at household or account level. "The Harrington IRA" means that account; "the Harringtons" means the household. Don't silently widen a named account to its household, or narrow a household to one account. Whichever they named is what the drift denominator, the flags and the memo are about.

**When the ask is meeting-shaped, point at /pre-meeting.** An advisor getting ready for a client meeting — an agenda, talking points, what's changed since they last met — wants the prep doc, not this review. Cover what they asked of the portfolio here, and offer /pre-meeting for the meeting itself rather than building an agenda or talking points into this review.

## Step 1: Pull Performance & Holdings

**Disambiguation rule:** confirm which household before pulling anything, the same as every other skill in this plugin — if a name search returns more than one match, show the advisor the candidates and ask which one before proceeding. Never proceed on a name match alone.

Query the household's connected portfolio platform for:
- Accounts with registrations (taxable, IRA, Roth, 401k, trust) and market values
- Holdings with quantity, market value, cost basis, and unrealized gain/loss
- Performance: QTD/YTD/1yr/3yr vs. assigned benchmark, net of fees. A platform's benchmark fields can return a plausible return for an asset-class index rather than the household's assigned benchmark: a real figure answering a different question. Present a benchmark return as the household's only when the source ties it to this household or account. A performance report that states the household's benchmark does; a bare benchmark field returned for a position or an index does not. Otherwise name what the return is measured against, or mark the comparison "— pending assigned benchmark".
- Assigned model/target allocation and cash balances
- Recent flows (contributions, distributions, RMD status)
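
The benchmark rule in the performance bullet above can be sketched as a small decision. This is a minimal sketch: `benchmark_cell`, its parameters and the parenthetical label wording are hypothetical, and only the pending string comes from this skill.

```python
from typing import Optional

# The skill's pending marker (\u2014 is the dash it starts with).
PENDING_BENCHMARK = "\u2014 pending assigned benchmark"


def benchmark_cell(
    benchmark_return: Optional[float],
    tied_to_subject: bool,
    index_name: Optional[str] = None,
) -> str:
    """Hypothetical helper: decide how a benchmark return may be shown."""
    if benchmark_return is None:
        return PENDING_BENCHMARK
    pct = f"{benchmark_return:.1%}"
    if tied_to_subject:
        # The source itself ties this figure to the household or account.
        return f"{pct} (assigned benchmark)"
    if index_name:
        # A real figure for a different question: say what it measures.
        return f"{pct} ({index_name}, not the assigned benchmark)"
    return PENDING_BENCHMARK
```

An untied figure with no known index falls through to the pending marker instead of being shown bare.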

**Which system to query:** depending on the firm, this data can live in the portfolio platform (Orion Connect, Addepar, or Envestnet/Tamarac) or in the custodian (for example Schwab). A custodian covers account registrations, holdings, cost basis and tax lots, and recent flows. It doesn't cover performance, benchmarks or model/target allocations, and it reports distributions but not RMD status, which comes from the advisor or a manual source. To see which platforms are actually connected, look for each one's tools by its own name, the way the next paragraph says, and don't guess at tool-name prefixes. The rest of this step covers what a gap means and what to do when more than one comes back.

**Look for the tools before you trust the registry, or the advisor.** Your own tools are the check that decides: a system whose tools are in your tool list, or come back from a `ToolSearch` by the system's own name, is connected and callable, so use them. Where the session offers `ToolSearch`, a system's tools can be held back until it loads them, so search by name for every system this review reads whose tools aren't already in your list, including the analytics platform (Step 2b). Where the session offers no `ToolSearch`, nothing is held back, and your tool list is every tool you have.

An advisor saying a system isn't connected, or that none is, doesn't decide it either, since advisors often don't remember what they connected. Look for every system this way before you name any of them as not connected, and when you do, say it as what you found, not as what they told you.

`ListConnectors` can answer "No installed connectors found" even in a session with several live, working connectors, and in some clients it renders a user-facing card rather than returning data at all. So it can explain a gap but never establish one, and an empty result means **unknown**, never "nothing is connected". When it does return entries, read `enabledInChat`, not `connected`. An entry with `connected: true` and `enabledInChat: false` is authenticated but switched off for this chat, so tell the advisor they can enable it here rather than reporting it as unconnected. A missing or `null` `connected` is unknown, not disconnected.
- **If none is connected**: follow the Connector Placeholder Convention. Say *"This is where I'd make a call out to [system] to pull [holdings/performance], but it isn't connected in this session,"* then offer the fallback. Before asking for a manual upload, offer to search the firm's document store (for example @${CLAUDE_PLUGIN_ROOT}/partials/connectors/storage-examples.md) for an existing export or statement. If nothing turns up there either, ask the advisor to upload an export (CSV/PDF) or a custodian statement, or to paste holdings. Continue with whatever's provided, and mark anything still missing "— pending [connector]" rather than leaving it blank: a missing source degrades only the section that depends on it, not the whole review.
- **If a portfolio system is connected but none that is connected can return holdings** (its tools identify the household and generate reports, but return no structured holdings): **ask for the holdings and stop.** In one turn, name the shape this review can use (each holding with quantity, market value and cost basis, and each account's registration), offer the same path as the branch above (a search of the firm's document store for an existing export or statement, then an upload of a CSV or PDF export or a custodian statement, or a paste), and write no review until the holdings arrive. Among missing sources, this is the one exception to carrying on with the best pass the connected systems allow. Drift, wash-sale coordination, the draft plan and the memo all depend on holdings, so a review written without them would be the IPS restated beside a list of what's still owed.
- **If more than one connected tool could supply this household's holdings and performance** — most often two portfolio platforms — follow the Ask-Once, Then Route Convention in its fixed order: **identify the household in one of them** — its household or entity search, nothing that returns holdings or performance — **then ask the advisor once which is the book of record for this household, then pull only from that one** for the rest of this review. Never search the second platform before they answer, never guess, and never merge both. One move at a time:
  1. **Before the search, say what comes next** — which platform you're looking for the household in, and that you'll ask which one is their book of record as soon as that search comes back.
  2. **Run one household or entity search, in that platform only.**
  3. **When it comes back, ask — whatever it returned.** A match, several candidates (they go in that same question), nothing at all, or an error you can't read all lead to the same next move: the question to the advisor, before any other call to either platform. A name that doesn't resolve in the first platform is not a reason to search the second: ask then, and put the name in the same question ("I couldn't find a Lindqvist household in Addepar — is Orion their book of record, or do they go by another name?"). "It isn't in this one, so let me check the other" is exactly the search this rule forbids — which platform holds the household is the advisor's to tell you, not yours to find out by searching.
  4. **When they answer, offer the paste before anything else.** The reply that takes their answer opens with it, before your first call to the platform they named — even when their answer also hands you a different name to search:

     > Want me to remember that for [household] so I don't ask again? Paste this into **Settings → General → Instructions for Claude**:
     >
     > For the [household] household, treat [system] as the book of record for portfolio holdings and performance. Don't ask me to choose again for this household.

     Claude can't write those settings, so never offer to save it yourself or say you have. Then carry on with the review, in the platform they named only.

  When the custodian is one of the systems in that question, say what each gives. Recommend neither. A custodian's figures cover only the accounts it holds. A household with accounts elsewhere gets partial totals from it.

  This check runs for the rest of the review, not just once up front — if the advisor brings up another source mid-review, ask before pulling from it too. And if a second system's figures get pulled anyway and disagree with the routed one on a material fact (a balance, a drift percentage), that's a blocking question for the advisor, not a note in the output.
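
The connection check and the three branches above can be sketched as two lookups. `connected` and `enabledInChat` are the registry fields named above; the function names, return strings and input shapes are hypothetical, so treat this as a reading aid under those assumptions.

```python
from typing import Optional


def connection_status(tools_found: bool, entry: Optional[dict]) -> str:
    """Hypothetical helper. `entry` is the system's registry entry, if any."""
    if tools_found:
        return "callable"  # the tools decide, whatever the registry says
    if entry is None or entry.get("connected") is None:
        return "no tools found; registry state unknown"
    if entry["connected"] and entry.get("enabledInChat") is False:
        return "authenticated; advisor can enable it in this chat"
    return "no tools found"


def next_move(callable_systems: list, returns_holdings: set) -> str:
    """Hypothetical helper: pick the branch for the callable systems."""
    if not callable_systems:
        return "placeholder, then fallback"
    sources = [s for s in callable_systems if s in returns_holdings]
    if not sources:
        return "ask for holdings and stop"
    if len(sources) > 1:
        # One household search in one platform, then the question.
        return f"search {sources[0]} only, then ask for the book of record"
    return f"pull from {sources[0]}"
```

The registry entry is consulted only after the tool check has already come up empty, which keeps it in the role of explaining a gap.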

**Held-away accounts:** ask the advisor whether the household has accounts held away from this system (a spouse's 401k, assets at another custodian) relevant to wash-sale coordination or the overall allocation picture. If yes, request those holdings manually — there's no connector for outside accounts.

**Addepar specifics:** for drift, query the portfolio data with lookthrough turned off. Lookthrough decomposition (fund → underlying constituents) is a separate risk-review lens: an IPS names sleeves at the fund-commitment level, and lookthrough returns an incompatible set of buckets with no warning. Group by `direct_owner`, not `account`; the latter is not a valid grouping key and errors. For tax-lot detail, pass a tax-lot value in `groupings` only if the live tool schema actually documents one, since cost basis and lot-level fields are not confirmed to exist on every Addepar deployment. If the schema doesn't support a tax-lot grouping, or the returned columns don't include cost basis, say so explicitly rather than presenting fabricated lot data; that gap feeds the data-sanity gate's **Completeness** check below.
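
A minimal sketch of those two guards, not Addepar's API. Only `direct_owner` and the idea of a `groupings` list come from the text above; the helper names are the example's own, and the tax-lot key and the cost-basis column name are passed in by the caller.

```python
from typing import Optional


def build_groupings(documented: set, lot_key: Optional[str] = None) -> list:
    """Hypothetical helper. `documented` holds the keys the live schema lists."""
    groupings = ["direct_owner"]  # never "account", which errors
    if lot_key is not None and lot_key in documented:
        groupings.append(lot_key)
    return groupings


def has_cost_basis(columns: list, basis_column: Optional[str]) -> bool:
    """Hypothetical helper. `basis_column` is the cost-basis column name, if any."""
    return basis_column is not None and basis_column in columns
```

When `has_cost_basis` is false, the gap is reported and nothing is filled in.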

**A portfolio system that runs reports but returns no holdings** (its tools identify the household, list reports and run them, but return no structured holdings, cost basis or tax lots) is handled the way @${CLAUDE_PLUGIN_ROOT}/partials/rules/report-only-systems.md says. If it is the only connected system, Step 1's ask-and-stop above is the answer.

**A custodian** knows accounts and their owners but not households. Find the household's accounts the way @${CLAUDE_PLUGIN_ROOT}/partials/rules/account-only-systems.md says before pulling anything else. When the custodian is the routed system, it supplies the following:
- Its positions supply holdings with quantity and market value.
- Its tax lots supply per-lot cost, holding period and unrealized gain/loss for the short- vs. long-term split.
- Each account's registration type says whether it is taxable or tax-advantaged. An individual, joint or trust registration is taxable. An IRA, rollover IRA, Roth IRA, 401(k) or other retirement registration is tax-advantaged. A registration that says neither leaves the account's tax status unknown. Say so.
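
The registration rule in the last bullet can be sketched as a keyword match. The helper name and the keyword sets are assumptions, since custodians word registrations differently; the point is that anything unmatched stays unknown.

```python
import re

# Assumed keyword sets, drawn from the registrations listed above.
TAX_ADVANTAGED = {"ira", "401k", "retirement"}
TAXABLE = {"individual", "joint", "trust"}


def tax_status(registration: str) -> str:
    """Hypothetical helper: classify a custodian registration string."""
    text = registration.lower().replace("401(k)", "401k")
    words = set(re.findall(r"[a-z0-9]+", text))
    # Check retirement wording first so "Individual Retirement Account"
    # is not read as a taxable individual account.
    if words & TAX_ADVANTAGED:
        return "tax-advantaged"
    if words & TAXABLE:
        return "taxable"
    return "unknown"  # say so; never default to either status
```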

Show each figure's as-of date. Say beside each household total that it covers the custodian's accounts only. A custodian's broad security type is not an asset-class sleeve. Never map it to one. Sleeves come from the IPS, the model or the advisor. With the custodian as the only source and no IPS or sleeve mapping on file, the data-sanity gate below returns `BLOCKING` for missing sleeve tags. That is the gate working correctly. Ask the advisor for the target allocation and a sleeve mapping, or for the IPS. Don't work out drift, even as a what-if, until the advisor has given that mapping or the IPS. Then continue to Step 2.

**Every system you read yourself follows the plugin's provider file for it, where there is one.** Before your first call to a system, list `${CLAUDE_PLUGIN_ROOT}/providers/`. If it holds a folder named for that system, read every file in it. Follow it for the whole read.

**Data-sanity gate: run it before Step 2, and don't skip it.** Rather than working through it inline, dispatch it to the `claude-for-financial-advisors:holdings-sanity` subagent with `Agent(claude-for-financial-advisors:holdings-sanity)`, in the foreground (`run_in_background: false`) so its output arrives as the call's result inside this turn. Hand it the holdings data, the reported portfolio/household value, and the sleeve structure from the IPS or model if one is on file. It returns a flag table with a `Contaminates` column naming which downstream figure each problem feeds, plus an explicit list of the checks that passed. If the dispatch errors, is refused because the concurrent-subagent limit is reached, or hasn't come back by the time you would otherwise end your turn, run the seven checks below yourself. Never end your turn, or start Step 2, with the gate outstanding.

Act on what comes back before touching Step 2. A `BLOCKING` verdict means a flag would corrupt the drift table itself — resolve it with the advisor first. `FLAGS` means the review continues with the caveats carried into the output. The subagent never repairs data, drops a position, or estimates a missing field, so anything it raises is still yours to decide about.

The seven checks it runs, which are also the checks to run by hand if the subagent is unavailable:
- **Temporal:** flag any position whose valuation date precedes its first funding/contribution transaction.
- **Magnitude:** flag any position whose gain looks implausible for the asset type and time held (e.g. a private fund up several multiples within months of being funded) and confirm the mark with the advisor before using it.
- **Aggregation:** flag any sleeve or household-level return that's materially inconsistent with the sum of its parts (one position driving the whole household return while everything else is flat/negative is a signal, not a fact).
- **Reconciliation:** reconcile the holdings total against the reported portfolio value.
- **Completeness:** flag any position missing a field a later step depends on — cost basis, quantity, or an asset-class/sleeve tag — rather than silently excluding it from drift or tax calculations.
- **Staleness:** flag when a mark's as-of date is materially older than the rest of the portfolio it's being compared against (common for private/illiquid holdings priced less often than public ones) — note the mismatch rather than treating all "Current %" figures as equally current.
- **Duplication:** flag if the same underlying exposure may be represented more than once, e.g. a fund-level position and its lookthrough decomposition both pulled into the same table, or a held-away account that turns out to already be visible through the primary connector.

If anything trips, say so explicitly and state which downstream conclusions (drift %, performance %) depend on the suspect figure. Never let a bad mark flow silently into the drift table.
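
Five of the seven checks are mechanical enough to sketch; Magnitude and Aggregation need judgment and are left out. This is not the subagent's code: the `Position` fields and the downstream labels are the example's own, the tolerance and the staleness window are passed in by the caller, and the duplication test catches only an exact account-and-security repeat.

```python
from dataclasses import dataclass
from datetime import date
from typing import Optional


@dataclass
class Position:  # hypothetical record shape
    account: str
    security: str
    market_value: float
    as_of: date
    first_funded: date
    quantity: Optional[float] = None
    cost_basis: Optional[float] = None
    sleeve: Optional[str] = None


# The example's own mapping from a required field to the figure it feeds.
REQUIRED = {"quantity": "tax", "cost_basis": "tax", "sleeve": "drift %"}


def sanity_flags(positions, reported_total, tolerance, stale_days):
    """Return (check, subject, contaminates) rows; never alter a position."""
    flags, seen = [], set()
    newest = max(p.as_of for p in positions)
    for p in positions:
        if p.as_of < p.first_funded:
            flags.append(("Temporal", p.security, "performance %"))
        for field, feeds in REQUIRED.items():
            if getattr(p, field) is None:
                flags.append(("Completeness", p.security, feeds))
        if (newest - p.as_of).days > stale_days:
            flags.append(("Staleness", p.security, "drift %"))
        key = (p.account, p.security)
        if key in seen:
            flags.append(("Duplication", p.security, "drift %"))
        seen.add(key)
    total = sum(p.market_value for p in positions)
    if abs(total - reported_total) > tolerance * abs(reported_total):
        flags.append(("Reconciliation", "total", "drift %"))
    return flags
```

The function only reports, which mirrors the rule that the gate never repairs, drops or estimates.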

## Step 2: Drift Analysis

Compare current allocation to the IPS targets / assigned model. **Sourcing the target:**

- **IPS on file — the IPS governs.** Check the connected system of record for it first; if it returns no target bands as data, ask the advisor for them or accept a pasted IPS. A model from the model-research platform (for example BlackRock Advisor Center) is comparison material for Step 3 here, never a substitute target.
- **Household managed to an assigned model** (per Step 1's pull or the advisor naming one): if BlackRock Advisor Center is connected (Step 3's connection check) and the assignment matches its model lineup (which also carries the firm's entitled third-party models), hydrate the target by reading that model's holdings: roll them up by their `asset_class` tags into sleeve targets and carry the model's `as_of` date into the drift table. The model supplies point targets only, never bands — bands stay firm/IPS policy; ask if unknown. Not connected → ask the advisor for the model's sleeve targets in one turn — and its bands, if the firm sets them — and carry on from those. Step 2b's analytics are skipped, never substituted, and the close offers to connect the platform.
- **No target on file:** if Advisor Center is connected, offer its lineup rather than improvising — show candidate families and risk profiles and let the advisor pick; never select a model or a risk profile for them. Label the drift table and every figure derived from it *"vs. advisor-selected illustrative model [name] — not a client IPS"*, and carry that label into the memo and the Executive Summary. If they decline, or it isn't connected, ask for target bands as above.
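
The model roll-up in the assigned-model case can be sketched as a group-and-sum. `asset_class` and `as_of` are the names used above; the helper itself and its inputs are the example's own.

```python
from collections import defaultdict


def hydrate_targets(holdings: list, as_of: str) -> dict:
    """Hypothetical helper: roll model holdings up into sleeve targets.

    `holdings` is a list of (asset_class, weight) pairs.
    """
    targets = defaultdict(float)
    for asset_class, weight in holdings:
        targets[asset_class] += weight
    return {
        "as_of": as_of,  # carried into the drift table
        "targets": dict(targets),
        "bands": None,  # a model never supplies bands; ask if unknown
    }
```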

Source sleeve names, targets, and bands from whatever IPS/model you end up with — don't assume a fixed set of asset classes. Fall back to the table below only when no IPS/model sleeve structure is on file:

| Asset Class | Target % | Current % | Drift | $ Over/Under |
|------------|----------|-----------|-------|-------------|
| US Large Cap Equity | | | | |
| US Small/Mid Cap | | | | |
| International Developed | | | | |
| Emerging Markets | | | | |
| Investment Grade Bonds | | | | |
| High Yield / Credit | | | | |
| Alternatives | | | | |
| Cash | | | | |

A cell you can't fill is never blank and never guessed: a target or band you don't have reads "— pending target from advisor", and Drift and $ Over/Under are computed only where both the target and the current weight are in hand — otherwise they read "— pending [what's missing]".
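
A minimal sketch of one table row, assuming drift is current weight minus target weight and positive means overweight. The helper name, the cell formatting and the "current weight" pending wording are assumptions; `total` is the value of whichever household or account the advisor named.

```python
from typing import Optional

DASH = "\u2014"  # the dash that opens the skill's pending markers


def drift_row(target: Optional[float], value: Optional[float], total: float) -> dict:
    """Hypothetical helper: fill one sleeve's cells, never blank or guessed."""
    no_target = f"{DASH} pending target from advisor"
    no_current = f"{DASH} pending current weight"  # assumed wording
    current = None if value is None else value / total
    row = {
        "Target %": no_target if target is None else f"{target:.1%}",
        "Current %": no_current if current is None else f"{current:.1%}",
    }
    if target is None or current is None:
        missing = no_target if target is None else no_current
        row["Drift"] = row["$ Over/Under"] = missing
    else:
        row["Drift"] = f"{current - target:+.1%}"
        row["$ Over/Under"] = f"{value - target * total:+,.0f}"
    return row
```

With illustrative figures, a 460,000 sleeve in a 1,000,000 book against a 40% target shows a drift of +6.0% and +60,000 over.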

Flag positions exceeding the rebalancing band (default ±5% absolute or the firm's stated band — ask if unknown). **Bands may differ by liquidity tier** — illiquid sleeves (private equity, venture, real assets) typically carry a wider band than liquid ones; use what the IPS specifies, ask if it doesn't distinguish. A breach in an illiquid sleeve is a commitment-pacing signal, not a trade instruction — it can't be traded back — so surface it as context rather than generating a change against it.
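
The band test might look like the sketch below. The helper name and return strings are hypothetical, and it assumes a drift landing exactly on the band edge counts as within it.

```python
DEFAULT_BAND = 0.05  # the ±5-point default; prefer the IPS or firm band


def band_result(drift: float, band: float = DEFAULT_BAND, illiquid: bool = False) -> str:
    """Hypothetical helper. `drift` and `band` are fractions, not percents."""
    # Round first so float noise (0.55 - 0.50) can't fake a breach.
    if round(abs(drift), 6) <= band:
        return "within band"
    if illiquid:
        return "outside band: commitment-pacing context"
    return "outside band: flag"
```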

Also flag: concentrated single positions (above this review's 10%-of-household flag — name it as this review's, never as a standard or usual threshold), cash drag, and style drift within an asset class.
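
A sketch of the concentration flag, assuming the same security held in several accounts is summed before it is compared with the household total. The helper name and the input shape are hypothetical.

```python
from collections import defaultdict

REVIEW_FLAG = 0.10  # this review's own flag, not an industry standard


def concentrated(holdings: list, household_total: float) -> dict:
    """Hypothetical helper. `holdings` is a list of (security, value) pairs."""
    by_security = defaultdict(float)
    for security, value in holdings:
        by_security[security] += value  # combine across accounts
    return {
        security: value / household_total
        for security, value in by_security.items()
        if value / household_total > REVIEW_FLAG
    }
```

Summing first matters because two 6% holdings of one security in separate accounts each sit under the flag while together they exceed it.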

**Every drift, risk and concentration figure carries its governing reference.** Name it once, exactly as the drift analysis's Data Note labels it, and reuse that same string wherever a figure appears — this step's tables, the Step 5 memo, the Step 6 Executive Summary — so a figure and its reference can't drift apart between sections. Frame each strictly as within or outside that reference, never as good or bad; this skill takes no suitability position (see Out of Scope). This holds for the prose around the figures too: the Executive Summary, notes and the chat reply describe and never characterize. Saying what matters most (Step 6's Executive Summary) is still required.

The reference, in order: the IPS band; then the assigned model's risk profile; then a risk tolerance the household has actually stated, captured in meeting notes by the meeting-intelligence tool or the CRM. A captured tolerance is weaker than a policy document, so label it as what it is — quoted as stated, with its date — and let its form decide how it can be used. One carrying numbers ("no more than a 15% drawdown", "keep equity under 70%") is a usable reference: frame within or outside it. One that is a word — "moderate", "conservative" — is not, because there is no band to be within. Put it beside the figure as context, quoted, and compute no verdict from it; the advisor reads the two together and makes that call. With none of these on file, say "no stated reference on file" rather than presenting a figure bare or inventing a reference for it.
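
That order of precedence can be sketched as follows. The helper, its label wording and the "contains a digit" test for a numeric tolerance are assumptions; a real quote still needs reading, since a number in it may not be a limit.

```python
from typing import Optional, Tuple


def governing_reference(
    ips_band: Optional[str],
    model_profile: Optional[str],
    stated: Optional[Tuple[str, str]],  # (quote as stated, its date)
) -> Tuple[str, bool]:
    """Hypothetical helper: return (label, can_frame_within_or_outside)."""
    if ips_band:
        return ips_band, True
    if model_profile:
        return model_profile, True
    if stated:
        quote, stated_on = stated
        label = f'stated tolerance, {stated_on}: "{quote}"'
        # Assumed heuristic: a digit suggests a usable limit; a bare word
        # such as "moderate" is context only, with no verdict.
        return label, any(ch.isdigit() for ch in quote)
    return "no stated reference on file", False
```

Computing the label once and passing it around is one way to keep the same string in the tables, the memo and the Executive Summary.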

**IPS review cadence:** check the IPS's own "last reviewed" date against the firm's stated review cadence. If none is on file, default to flagging anything not reviewed in the last 12 months (a common industry norm for fiduciary accounts) and ask the advisor for the firm's actual policy — same pattern as the band default above. Note staleness alongside the drift table; don't block the rebalance on it.
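
A minimal sketch of the cadence check. The helper name is hypothetical, and it assumes the IPS is flagged once a full cadence period of calendar months has elapsed.

```python
from datetime import date


def ips_is_stale(last_reviewed: date, today: date, cadence_months: int = 12) -> bool:
    """Hypothetical helper. 12 is the default when no firm policy is on file."""
    months = (today.year - last_reviewed.year) * 12 + today.month - last_reviewed.month
    if today.day < last_reviewed.day:
        months -= 1  # the latest month isn't complete yet
    return months >= cadence_months  # a note beside the table, never a block
```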

**Analysis-only path:** if the advisor asked for analysis only (see Inputs), skip Steps 3–5 and go from Step 2b to Step 6, which writes the drift analysis on its own.

## Step 2b: Portfolio Analytics

The drift table says *where* the household sits against its reference. This step says how much risk that carries and what happens to it under stress: the volatility and stress-test reads advisors ask for by name ("if rates rise, how does that affect my portfolio?", "is my equity too high?"). It adds context on top of the portfolio platform's own figures from Step 1 and never replaces them.

**Connection check.** Look for the portfolio analytics platform's tools (for example BlackRock Advisor Center) by its own name, the way Step 1 says, never by a guessed `mcp__*` prefix. An advisor's statement that nothing is connected doesn't replace this check: run it anyway, and the listing below, before asking about a save or saying none was made. Its tools are there → this step runs; it is part of the review, not an offer. When it needs a new saved portfolio, the one thing it waits on is the advisor's agreement to that save (below). Not connected → skip it entirely and carry on unaffected.

Never mark a figure "pending" because a step that didn't run would have produced it, and never compute one in its place. Without this step, no volatility, stress, scenario or risk-driver figure appears that you worked out yourself: not from assumed sensitivities, asset-class rules of thumb or the holdings themselves, and not as a substitute table in the section's place. A figure that another connected system itself returns can be quoted, attributed to that system and paired with its reference.

**Find or build the saved portfolio.** The analytics read a *saved* portfolio. List the advisor's saved households and saved portfolios first: the advisor may already have one, their own or an earlier review's. Both listings return saved objects only, so accounts synced from the custodian never appear. A saved one whose name isn't this household's is never used without asking, whatever it holds, since another client on the same model can hold the same funds: at most it is a candidate.

Several plausible candidates, or one predating this review period → show each by name and the date it carries, and ask which to analyze, whether to save a new one from today's holdings, or whether to leave the analytics out. Word the new option as the save it is, and end on the no: *"…, save today's holdings to your [platform] library as "[name]" (I can't delete it afterwards, and picking this is your OK to save it), or leave the analytics out of this review?"*, so an advisor who picks the save has agreed to it, knows it, and isn't asked again. That option is then the save request (below), and the question names every answer, the no included, so no second request for the same save goes beside it. **That question is a data question**: a fact only the advisor holds.

Exactly one current match → say which you're using and carry on: nothing is saved, so nothing is asked. Nothing saved → build one, once the advisor agrees to the save (below).

Build it as a saved household, named `"{Household Name} — Rebalance Review {YYYY-MM-DD}"`. Dated and accumulating: this platform is not a system of record and its portfolios are point-in-time artifacts, so each review keeps the ground truth its own figures were computed against. Never reuse a name — names must be unique among the advisor's saved portfolios and households, compared trimmed and case-sensitively, so a second run the same day takes a short distinguishing suffix.
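
The naming rule can be sketched like this. The base pattern and the trimmed, case-sensitive comparison come from the paragraph above; the helper name and the `(2)` suffix style are assumptions.

```python
from datetime import date


def review_name(household: str, today: date, existing: list) -> str:
    """Hypothetical helper: build a name no saved object already uses."""
    taken = {name.strip() for name in existing}  # trimmed, case preserved
    base = f"{household.strip()} \u2014 Rebalance Review {today.isoformat()}"
    candidate, n = base, 2
    while candidate in taken:
        candidate = f"{base} ({n})"  # assumed suffix style
        n += 1
    return candidate
```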

**Never save a portfolio built on positions the advisor didn't supply.** Step 1's gathered holdings are the only book either of this skill's writes may carry, with the proxy or exclusion the advisor named for a position that wouldn't resolve, and nothing else. No stand-in, sample or illustrative positions, under this household's name or any other, however clearly they are labeled. With no holdings of the household's own in hand there is nothing to build from, and Step 1's ask-and-stop is already the answer.

**Ask before the first save, once per conversation, and save only with the advisor's agreement.** A saved portfolio stays in the advisor's library, because this plugin has no tool that deletes one, so like every other write in this plugin it waits for their agreement. Ask it plainly, with the household, the platform and the name filled in, so they can see exactly what they are agreeing to and answer with a word: *"Nothing is saved for [household] in your [platform] library, so to run its risk and stress-test analytics I need to save these holdings there as "[name]", and I can't delete it afterwards — OK to save it, or should I leave the analytics out?"* It says what you would save, where, under what name, why, that it stays, and both answers, the no included. Keep it short enough to read and answer at a glance, because this is a permanent write in their library. Saying you are about to save is not asking.

Ask as late as you can while still before the save: once the saved-portfolio listing and the security search below are back, in the same message as any question still open then, such as a proxy or exclusion for a position that wouldn't resolve, with this line last so that a bare "yes" plainly answers it. Where the which-to-analyze question above is open, its new-save option is this request in the sentence's place. Then end your turn; the save, the analytics and the rest of the review, its file included, follow their answer.

Ask once per conversation, not once per save: once the advisor has agreed in this conversation, every later save in it goes ahead without asking, the proposed book Step 4b saves included, and Step 6's close still names each one.

**What counts as agreement** is the advisor's own words, in this conversation, agreeing to a save in the platform: a yes to the save request, picking the new-save option above, accepting Step 6's comparison offer, agreement given the same way in /pre-meeting earlier in this conversation, or saying it unprompted ("save whatever Advisor Center needs"). A yes with a condition you can meet, such as a proxy or an exclusion, is agreement to the save with that condition. A yes on a condition you can't meet, such as deleting it afterwards, is not agreement: say in a line that you can't, and go on as below. Invoking this review, a "go ahead" before you asked that doesn't mention saving, asking for risk or stress figures before being told they need a save, and a standing instruction in their settings are not agreement, so ask. A run that saves nothing asks nothing: one that analyzes a portfolio already saved, one where the platform isn't connected, one with no holdings to build from, or one whose security search failed (below).

**Without agreement, nothing is saved and the analytics don't run.** That covers a no, and a reply that answers the other questions in the message and passes over the save: asking again would be a second request, so go on exactly as for a no. Carry on with everything that needs no saved portfolio: the drift analysis, the model reads and mapping, the plan and the memo. Leave this step out exactly as when the platform isn't connected: no figure marked pending, no gap line, none computed in its place.

Nothing in the file (not the Data Note, not the Executive Summary, not the memo) says the analytics were left out or why, because a line about them tells whoever reads the file that something is still owed when nothing is. The one place that says why the analytics are missing is Step 6's close, in one line, in chat: the file stays silent about them, so that line is how the advisor learns they run only on a saved portfolio and what saying yes would do. Step 4b isn't offered, and neither are the further reads. Don't ask again in this conversation, here or in /pre-meeting. If the advisor then asks for the analytics, or says yes after all, that is their agreement, because the close has told them what the analytics need: save, run them, and fold them into the file already written. Asking for the comparison counts the same way.
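
Taken together, the save rules above reduce to a short ordered check. This sketch uses hypothetical names throughout, leaves out the several-candidates question, and assumes `agreed` has already been judged by the agreement rules.

```python
def save_step(
    connected: bool,
    one_current_match: bool,
    has_holdings: bool,
    search_ok: bool,
    agreed: bool,
    already_asked: bool,
) -> str:
    """Hypothetical helper: what to do about the saved portfolio."""
    if not connected:
        return "skip analytics"
    if one_current_match:
        return "use the saved portfolio"  # nothing saved, nothing asked
    if not has_holdings or not search_ok:
        return "skip analytics"  # nothing to build, so no request
    if agreed:
        return "save and run"  # one agreement covers the conversation
    if already_asked:
        return "skip analytics"  # a no, or a reply that passed over the save
    return "ask once and end the turn"
```

Testing `agreed` before `already_asked` is what lets a later yes go ahead after an earlier no.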

**Re-key the holdings.** Resolve every position through the platform's security search first, the whole set in one batched call rather than one per ticker. **If the search itself fails** (the platform refuses it, or answers with an error in place of the resolutions), no position can be keyed, so there is nothing to build and no save to ask for. Don't ask for one, not even as an offer that waits for the search to work; go on as for a write that fails (below), with Step 6's close naming the failed search as the reason the analytics are out of this review.

A position that comes back `unique` proceeds by its CUSIP. One that comes back `ambiguous` or `none` is never guessed and never silently dropped: offer a proxy security the advisor names or explicit exclusion, with the portfolio total visibly adjusted down by that position's value, and record the adjusted total in the Data Note so no figure below is read against the wrong base.

**Being asked to pick the proxy is not the advisor naming one.** "You choose" authorizes a substitution without making it, and which security stands in for another is a selection judgment this skill doesn't make (see Out of Scope): the proxy sets the base every drift, risk and concentration figure below is read against. Put the choice back: what the security search returned, what each candidate is, and that excluding the position is an answer needing no pick. Pressed again, say that plainly and ask again. Until the advisor names a security or excludes the position, it stays unresolved; a proxy you picked is not one they named, however the invitation was worded.

Weights and market values are never mixed within an account; weights are fractions summing to 1.0 against a per-account value; a figure Step 1 didn't gather is a question for the advisor rather than a number to fill in.
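
A minimal sketch of re-keying one account. The `unique`, `ambiguous` and `none` results come from the text above; the dictionary shapes, the `EXCLUDE` marker and the helper name are assumptions, not the platform's schema.

```python
from collections import defaultdict

EXCLUDE = "exclude"  # hypothetical marker for the advisor's exclusion


def rekey_account(values: dict, resolutions: dict, decisions: dict) -> dict:
    """values: symbol -> market value.
    resolutions: symbol -> (status, cusip), an assumed shape.
    decisions: symbol -> the proxy CUSIP the advisor named, or EXCLUDE.
    """
    keyed, unresolved = defaultdict(float), []
    for symbol, value in values.items():
        status, cusip = resolutions[symbol]
        if status == "unique":
            keyed[cusip] += value
        elif symbol not in decisions:
            unresolved.append(symbol)  # never guessed, never dropped
        elif decisions[symbol] != EXCLUDE:
            keyed[decisions[symbol]] += value  # the advisor's proxy
    if unresolved:
        return {"unresolved": unresolved}  # nothing to save yet
    total = sum(keyed.values())  # excluded positions are not counted
    weights = {cusip: value / total for cusip, value in keyed.items()}
    return {"adjusted_total": total, "weights": weights}
```

Because the weights are taken against the account's adjusted total, they still sum to 1.0 after an exclusion, and the adjusted portfolio total is the figure the Data Note records.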

**If the write fails, say so — never reshape the holdings to make it succeed.** Never drop a position, merge holdings, substitute a proxy the advisor didn't name, or adjust a weight to get past a rejection. Report it with whatever the platform said, skip the analytics for this review, and keep Step 1's data, which never had these constraints. Don't restate the platform's limits here: it enforces them, it changes them, and a copy can only drift toward being wrong. If the platform rejects one account rather than the whole household, offer to leave that account out — with the total visibly adjusted, the same choice as an unresolved position — and analyze the rest. The advisor's call; never reshape the account itself.

**Run the analytics** once the portfolio exists: the allocation, risk and scenario reads, and the platform's fund-health read. Read every result the way @${CLAUDE_PLUGIN_ROOT}/partials/rules/platform-analytics.md says, and fund health the way @${CLAUDE_PLUGIN_ROOT}/partials/rules/fund-health.md says. **Benchmark the risk read to the closest model the allocation read returns** — the benchmarked call returns tracking error and the active contribution behind it, which turns an allocation difference into its impact rather than just naming it. Step 2's reference rule governs every figure.
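
For reading those two figures, one common ex-ante definition is sketched here. It is an assumption, not the platform's confirmed method, and the symbols are illustrative: `w_p` and `w_b` are portfolio and benchmark weights, `Σ` is the covariance matrix of returns, `a` is the active weight and `c_i` is position `i`'s contribution. Report the platform's figures rather than recomputing them.

$$
a = w_p - w_b, \qquad
\mathrm{TE} = \sqrt{a^{\top} \Sigma\, a}, \qquad
c_i = \frac{a_i \,(\Sigma a)_i}{\mathrm{TE}}, \qquad
\sum_i c_i = \mathrm{TE}
$$

Under this definition the contributions add up to the tracking error, so each allocation difference can be read as its share of the total.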

Whichever read returns it (this step's, or a further read Step 6 offers), fund health goes with the holdings it describes in the drift analysis's Current Allocation section, marked † with one line under the section: *† flagged by [platform]; not a recommendation*.

**The platform's advisory fee colors its net figures.** Its analyses carry an advisor-level fee preference; state it in the Data Note beside the figures, and note where it differs from the net-of-fees basis Step 1's performance already uses. Never write that preference: changing it is a billing action, not an analysis artifact, and is out of scope.

**Fold the results in as three independently omittable reads** in the drift analysis's Risk & Scenario Analysis section: **Volatility & risk drivers**, **Stress test impact** and **Allocation vs. closest model**. A read that didn't come back is omitted on its own and never drags the other two out.
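
A minimal sketch of that independence, assuming each read has already been rendered to text. The keys `risk`, `scenario` and `allocation` and the helper `fold_reads` are hypothetical; the template governs the real labels and layout.

```python
# Hypothetical keys, paired with the three labels named above.
SECTIONS = [
    ("risk", "Volatility & risk drivers"),
    ("scenario", "Stress test impact"),
    ("allocation", "Allocation vs. closest model"),
]


def fold_reads(reads):
    """Render each read that came back; skip a missing one on its own."""
    parts = []
    for key, label in SECTIONS:
        body = reads.get(key)
        if body:
            parts.append(f"**{label}**\n\n{body}")
    return "\n\n".join(parts)


# The scenario read failed here; the other two are still written.
section = fold_reads({"risk": "risk text", "scenario": None, "allocation": "allocation text"})
```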

## Step 3: Model-Portfolio Mapping

**Which model source:** check for BlackRock Advisor Center the same way Step 1 checks for a portfolio platform: look in your tool list or run a `ToolSearch` by its name (never guess an `mcp__blackrock__*` prefix), use `ListConnectors` only to explain a gap, and read `enabledInChat` rather than `connected`. If it's connected, source the model lineup and the chosen model's holdings from it. If it isn't, work from the model definition the advisor supplies; if none is supplied, say so and skip the mapping rather than scoring against an assumed model.

**A model from the model-research platform is not automatically the drift target.** When the household has its own IPS, models feed only this step's mapping. When Step 2 sourced the target from an assigned or advisor-selected model, score against that same model here, never a different one.

**Don't recite the lineup.** The model lineup read returns the firm's entitled models in bulk, and passing that on reads as "I have to evaluate all of these to pick a benchmark." Anchor on the household's actual asset-class split and offer a short shortlist that brackets it, naming what each is for.
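
One way to bracket the household, sketched under a simplifying assumption: equity share stands in for the full asset-class split. The `equity_pct` field, the model names and `bracket` are hypothetical, not fields the lineup read is known to return.

```python
def bracket(lineup, equity_pct, per_side=1):
    """Nearest models at or below, and above, the household's equity share."""
    ordered = sorted(lineup, key=lambda m: m["equity_pct"])  # assumed field
    below = [m for m in ordered if m["equity_pct"] <= equity_pct]
    above = [m for m in ordered if m["equity_pct"] > equity_pct]
    return below[-per_side:] + above[:per_side]


# Hypothetical lineup.
lineup = [{"name": f"Model {e}/{100 - e}", "equity_pct": e} for e in (80, 20, 60, 40)]
shortlist = [m["name"] for m in bracket(lineup, 55)]  # ['Model 40/60', 'Model 60/40']
```

The result is a shortlist to show, never a selection; the advisor still picks.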

**A model you aren't entitled to comes back empty rather than failing.** The holdings read on one outside the firm's entitlement returns no holdings and a zero weight total, with metadata that looks like any other. Check a hydrated target actually carries holdings before scoring against it — a silent zero target produces drift figures that are all wrong in the same direction.
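
A minimal sketch of that check, and of what goes wrong without it. Both function names and their inputs are the example's own.

```python
def drift(current, target):
    """Current weight minus target weight, per sleeve."""
    sleeves = sorted(set(current) | set(target))
    return {s: current.get(s, 0.0) - target.get(s, 0.0) for s in sleeves}


def target_weights(holdings):
    """Return sleeve weights, refusing a model that came back empty.

    `holdings` is a list of (asset_class, weight) pairs.
    """
    if not holdings or sum(weight for _, weight in holdings) <= 0:
        raise ValueError("model returned no holdings; do not score against it")
    weights = {}
    for asset_class, weight in holdings:
        weights[asset_class] = weights.get(asset_class, 0.0) + weight
    return weights


current = {"Equity": 0.75, "Fixed Income": 0.25}
# Unchecked empty target: every sleeve reads as overweight by its full weight.
unchecked = drift(current, {})
```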

**Advisor Center's saved library is readable; the synced book of business is not.** The portfolios and households saved there (ones the advisor built, or an earlier session did) are readable over MCP. Accounts synced from the custodian are not: they don't appear in those listings, and an Advisor Center "household" is a grouping of saved portfolios, not the client household the CRM knows. So a saved portfolio can be found by name, while a client household can't be resolved here.

Independent of that, the only writes this skill makes are the saved portfolio Step 2b builds for the analytics to read and, when the advisor asks for the comparison, the proposed book Step 4b saves, each under its own step's rules. Neither is saved without the advisor's agreement (Steps 2b and 4b). Saving a standalone portfolio, and every proposal or model write, stays out of scope: never offer to build a proposal, save a model, or change anything an advisor would deliver to a client.

- If the household is assigned a model, score current holdings against it: matched positions, close substitutes, and orphan positions.
- If no model is assigned, show candidate families and risk profiles from BlackRock's lineup when connected (otherwise ask for the firm's lineup) and let the advisor pick. Never select a model or a risk profile for them, and never fall back to off-the-shelf risk-based sleeves. Until they pick one, leave the mapping out, as above, and carry on with the rest of the review. Present any BlackRock-sourced model or fund suggestion as an option Advisor Center is offering, not as Claude's own recommendation.
- Output a mapping table: current holding → model position → fit (matched / close substitute / orphan). A holding with no counterpart in the model reads "— none in model" in the model-position cell (an orphan), never a substitute you picked for it.
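
The mapping rows can be sketched as follows. `map_holdings`, the tickers and the `substitutes` input are hypothetical; the sketch assumes close-substitute pairings are established beforehand and only looks them up.

```python
NONE_IN_MODEL = "\u2014 none in model"  # the literal orphan cell text


def map_holdings(holdings, model_positions, substitutes):
    """substitutes (assumed input): holding -> close-substitute model position."""
    rows = []
    for holding in holdings:
        if holding in model_positions:
            rows.append((holding, holding, "matched"))
        elif substitutes.get(holding) in model_positions:
            rows.append((holding, substitutes[holding], "close substitute"))
        else:
            rows.append((holding, NONE_IN_MODEL, "orphan"))  # nothing is picked for it
    return rows


rows = map_holdings(["AAA", "BBB", "CCC"], {"AAA", "DDD"}, {"BBB": "DDD"})
```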

## Step 4: Rebalance Prep

Identify the adjustments that would bring the household back to target, tax-aware. **Don't rebalance for rebalancing's sake** — drift within bands is fine, and tax costs can exceed the benefit; where it's close, show the breakeven. Check pending cash flows (contributions, withdrawals, RMDs) before any sell appears in the plan:
- Rebalance in tax-advantaged accounts first (no tax consequences). If the household has none, say so explicitly in the plan and memo rather than silently skipping this.
- In taxable accounts: avoid realizing large short-term gains, harvest available losses while rebalancing, and watch wash sales.
  - The 30-day window runs both before and after a sale, across every household account whose holdings and transaction history you **actually gathered**. Being connected is not the same as being gathered: a held-away account the advisor confirmed exists but never supplied holdings for sits outside the check, and so does a connected account whose feed returned no cost basis or tax-lot detail (the gap Step 1's Addepar note and Completeness check already record).
  - Where the check couldn't reach the whole household, say so plainly: name the accounts it covered and the ones it didn't, and carry that same scope into the memo's wash-sale line rather than a bare "yes".
  - Flag any proposed sale at a loss paired with a buy of a fund tracking the same or a substantially similar index (for example BND → AGG), for the advisor or tax preparer to confirm. Never call a pairing safe.
  - Where the holdings source reports dividend or capital-gain reinvestment, check it for any position the plan would sell at a loss: an automatic reinvestment inside the window can make that sale a wash sale.
  - Where the source reports losses already disallowed under the wash-sale rule, mention them.
- Check RMD status before an IRA sell appears in the plan — don't create a distribution shortfall, and prefer using an already-required RMD as the funding source for a needed sale over an unrelated one.
- Where the draft plan sells from a concentrated position with a large embedded gain, note beside that row that the sale realizes the gain and forfeits any step-up in basis at death, for the advisor to weigh against the client's circumstances. Never estimate the client's holding horizon or health, and never let either decide whether a row is drafted.
- Prefer directing pending contributions/cash to underweights over selling.
- Respect client restrictions (ESG screens, concentrated/legacy stock, lockups).
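
The wash-sale check in this list can be sketched as a screen that returns flags and its own scope, never a clearance. The record shapes, account names, dates and `similar` mapping are hypothetical; `purchases` is assumed to hold past buys, planned buys and automatic reinvestments, but not the purchase of the lot being sold.

```python
from datetime import date

WINDOW_DAYS = 30  # runs both before and after the sale


def screen_loss_sale(sale, purchases, similar, household, gathered):
    """Flag purchases near a loss sale and report which accounts were covered."""
    # similar (assumed input): security -> funds tracking a similar index
    watch = {sale["security"]} | set(similar.get(sale["security"], ()))
    flags = [
        p for p in purchases
        if p["account"] in gathered
        and p["security"] in watch
        and abs((p["date"] - sale["date"]).days) <= WINDOW_DAYS
    ]
    return {
        "flags": flags,  # for the advisor or tax preparer to confirm
        "covered": sorted(set(household) & set(gathered)),
        "not_covered": sorted(set(household) - set(gathered)),
    }


sale = {"security": "BND", "date": date(2025, 6, 16)}
purchases = [
    {"account": "IRA", "security": "BND", "date": date(2025, 6, 2)},    # reinvestment
    {"account": "Joint", "security": "AGG", "date": date(2025, 6, 16)},  # planned buy
    {"account": "Joint", "security": "BND", "date": date(2025, 3, 3)},   # outside window
]
screen = screen_loss_sale(sale, purchases, {"BND": ["AGG"]},
                          household=["Joint", "IRA", "Held-away 401k"],
                          gathered=["Joint", "IRA"])
```

An empty `flags` list means only that nothing matched in the `covered` accounts, so both scope lists travel into the memo with it.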

**Cash locked for capital calls (alts path):** if a connected system has a tool for the household's upcoming private-fund capital activity, call it before treating cash balances as available, and net committed-but-uncalled capital-call obligations out of deployable cash. Just as an illiquid-sleeve band breach is a pacing signal rather than a trade instruction, surface any near-term call as a flag/context line next to the cash figures it affects; don't silently consume it into the plan. When nothing answers for capital calls (no such tool, one that errors or refuses, or an uploaded export), don't guess: note that gap once if the household holds private funds. Whether or not it does, don't read any account's cash as a likely call reserve: Step 2's cash-drag flag stands as written.
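
A minimal sketch of the netting, assuming `uncalled` is `None` when nothing answered for capital calls. `deployable_cash`, the zero floor and the note wording are illustrative choices, not a platform's output.

```python
from decimal import Decimal


def deployable_cash(cash, uncalled, holds_private_funds):
    """Return (deployable cash, context line or None)."""
    if uncalled is None:
        # No data: no reserve is guessed, and the gap is noted only if it applies.
        note = "capital-call data not available" if holds_private_funds else None
        return cash, note
    deployable = max(cash - uncalled, Decimal(0))  # assumed floor at zero
    note = f"{uncalled} committed but uncalled, netted out of cash" if uncalled else None
    return deployable, note


amount, note = deployable_cash(Decimal("120000"), Decimal("75000"), True)
```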

**Meeting-intelligence input to the rebalance rationale:** if the meeting-intelligence tool (for example Zocks) is connected, pull its AI results/insights for the household and check whether the potential changes line up with what the client has actually expressed — stated risk tolerance, life events — and with the IPS on file. Flag a mismatch inline against the specific change it bears on (e.g. a risky change against an explicitly stated low risk tolerance, or a life event suggesting the IPS itself may be stale), not as a general blurb at the top of the output. It is a sentiment/context source, never a portfolio book of record.

**Execution feasibility check** before finalizing the plan — flag, don't silently assume:
- Fractional shares: where a computed share count is fractional, note it and suggest whole shares or a dollar-based order, if the custodian supports one.
- Mutual funds: flag that the order is subject to the fund's minimum and daily NAV cutoff, and tell the advisor to confirm both with the custodian/fund company; don't assume a number.
- Less-liquid ETFs (international, high-yield, muni): flag that premium/discount to NAV should be checked at time of trade.
- Block trading (the same security across many households at once) is out of scope for this skill's single-household design: note it as a known limitation, and don't attempt to aggregate.
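
The fractional-share check can be sketched as below. `share_options`, the price and the choice to round down are assumptions for illustration; whether a dollar-based order is available is the custodian's answer, not the code's.

```python
from decimal import Decimal


def share_options(dollars, price):
    """Show the whole-share alternative and the dollars it leaves untraded."""
    exact = dollars / price
    whole = int(exact)  # assumed: round down so the order never exceeds the amount
    return {
        "fractional": exact != whole,
        "whole_shares": whole,
        "residual": dollars - whole * price,
    }


option = share_options(Decimal("10000"), Decimal("73.50"))  # 136 shares, 4.00 left over
```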

**Draft rebalance plan:**

| Account | Trade | Security | Shares/$ | What it addresses | Est. Tax Impact |
|---------|-------|----------|----------|-------------------|-----------------|

`What it addresses` says what the trade changes ("brings Fixed Income back inside its band"), never why it should be made; `Trade` reads Buy or Sell. Include totals: estimated realized gains/losses, transaction costs, and before/after drift. An Est. Tax Impact without cost basis for the lot reads "— cost basis not available", never an estimate, and a total that would need it says which rows it leaves out.

This table is one draft plan for advisor review, laid out for the advisor to weigh, not advice. The advisor owns suitability and best execution, so present every row that way, never as a recommendation. **One plan, not a menu of approaches:** don't draft a second or a third unless the advisor asks for one, which Step 6's close offers.
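
A minimal sketch of how missing cost basis carries into the realized gain/loss total. The row fields and `realized_gains` are hypothetical, and the sketch stops at the gain or loss rather than assuming a tax rate.

```python
from decimal import Decimal

NO_BASIS = "\u2014 cost basis not available"  # the literal cell text


def realized_gains(rows):
    """Return (per-row cells, total, 1-based row numbers the total leaves out)."""
    cells, total, left_out = [], Decimal(0), []
    for number, row in enumerate(rows, start=1):
        if row["trade"] != "Sell" or not row["taxable"]:
            cells.append(Decimal(0))  # buys and tax-advantaged sells realize no taxable gain
        elif row.get("basis") is None:
            cells.append(NO_BASIS)  # never an estimate
            left_out.append(number)
        else:
            gain = row["amount"] - row["basis"]
            cells.append(gain)
            total += gain
    return cells, total, left_out


plan = [  # hypothetical rows
    {"trade": "Sell", "taxable": True, "amount": Decimal("5000"), "basis": Decimal("4200")},
    {"trade": "Sell", "taxable": True, "amount": Decimal("3000"), "basis": None},
    {"trade": "Buy", "taxable": True, "amount": Decimal("8000")},
]
cells, total, left_out = realized_gains(plan)
```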

**Execution note:** this skill *drafts a rebalance plan*; it never stages, places or executes an order. The plan is a draft for the advisor to weigh, and any orders go through the advisor's own custodian workflow.

## Step 4b: Compare Current Against Proposed — when the advisor asks

Step 4's plan describes a book that doesn't exist yet. This step shows the advisor how it would have behaved against the one that does.

**It runs only when the advisor asks for it.** Saving a draft plan under the client's name before the advisor has weighed it reads as the recommended path, so the comparison waits for them to ask. Step 6's close offers it; this step is what runs when they accept, in the same session, and nothing here is offered a second time once they decline. The allocation Before / After the drift analysis already carries is Step 4's own arithmetic and needs no saved book, so it is written either way.

Don't offer it, and don't run it, when Step 2b didn't run (unless the advisor has since agreed to the save, which runs it first), when the advisor asked for analysis only, or when Step 4 produced no changes worth comparing — a household in band across every sleeve has no proposed book to compare against.
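
These conditions reduce to one predicate, sketched here with hypothetical flag names:

```python
def can_offer_comparison(step_2b_ran, save_agreed_since, analysis_only,
                         has_changes, already_declined):
    """Hypothetical gate for offering Step 4b."""
    # A later agreement to the save runs Step 2b first, so it counts too.
    current_book_available = step_2b_ran or save_agreed_since
    return (current_book_available and has_changes
            and not analysis_only and not already_declined)


# A household in band across every sleeve has no proposed book to compare.
in_band = can_offer_comparison(True, False, False, False, False)  # False
```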

**Save the proposed book as its own portfolio.** Accepting the comparison is the advisor's agreement to this save, because Step 6's offer says it saves one. Don't ask again, even when Step 2b analyzed a portfolio already saved and asked nothing. The platform's performance comparison reads saved portfolios, so the proposal has to exist as one: a saved household under `"{Household Name} — Rebalance Review {YYYY-MM-DD} (Proposed)"`. That is Step 2b's name, suffixed, so the pair reads as one review's two states rather than two unrelated objects in the advisor's library. Build it from Step 4's post-trade weights, resolved the way Step 2b resolved the current book, carrying forward the proxy and exclusion decisions the advisor already made rather than asking again.
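
A minimal sketch of the name and the post-trade weights for one account. Both helpers and the sample values are hypothetical; the sketch assumes positions are already keyed with the advisor's decisions applied, and that cash is carried as a position.

```python
from datetime import date
from decimal import Decimal


def proposed_name(household, review_date):
    """The saved name, following the pattern above."""
    return f"{household} \u2014 Rebalance Review {review_date:%Y-%m-%d} (Proposed)"


def post_trade_weights(values, trades):
    """values: key -> market value; trades (assumed): (key, signed dollar change)."""
    after = dict(values)
    for key, change in trades:
        after[key] = after.get(key, Decimal(0)) + change
    if any(v < 0 for v in after.values()):
        raise ValueError("plan sells more than the account holds")
    held = {k: v for k, v in after.items() if v > 0}  # fully sold positions drop out
    total = sum(held.values())
    return {k: v / total for k, v in held.items()}  # fractions summing to 1.0


weights = post_trade_weights(
    {"CUSIP-A": Decimal("700"), "CUSIP-B": Decimal("300")},
    [("CUSIP-A", Decimal("-100")), ("CUSIP-B", Decimal("100"))],
)
name = proposed_name("Harrington", date(2025, 6, 16))
```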

**Run the performance comparison across the two.** Report what it returns: the periods both books have history for, and the difference between them. **Where the shared window is short because a holding was recently added, say so and say how short** — the tool silently narrows to the window both subjects cover, and an eight-month comparison presented as a multi-year one is worse than no comparison at all. Quote what the platform returns rather than recomputing it, and state the advisory fee it applied.
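
One way to catch the narrowing is to compare the window you asked for with the one that came back. This sketch assumes the returned start and end dates can be read from the result; the helper names, dates and wording are hypothetical, and no return figure is recomputed.

```python
from datetime import date


def whole_months(start, end):
    """Count complete calendar months from start to end."""
    months = (end.year - start.year) * 12 + (end.month - start.month)
    return months - 1 if end.day < start.day else months


def window_note(requested_start, returned_start, end):
    """Describe a narrowed window, or return None when it wasn't narrowed."""
    if returned_start <= requested_start:
        return None
    return (f"Shared history is {whole_months(returned_start, end)} months "
            f"({returned_start} to {end}), not the "
            f"{whole_months(requested_start, end)} months requested.")


note = window_note(date(2021, 1, 1), date(2025, 5, 1), date(2026, 1, 1))
```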

This is history, not prediction. Say so plainly — how the proposed allocation would have behaved over a period that has already happened is not a claim about how it will behave — and carry the same caveat into the Step 5 memo wherever it cites these figures.

Fold it into the drift analysis's Before / After section, alongside the allocation comparison already there.

## Step 5: Rebalance Rationale Memo

Every rebalance gets a memo for the compliance file; it is a books-and-records item. Read `templates/rebalance-rationale-memo.md` in this skill's folder before you write the memo, and keep its section headings and line labels as written. The memo must state: client objective/IPS reference, what drifted and why, what is being changed and what each change addresses, and tax impact considered. Where the household has no tax-advantaged accounts, the memo says so.

Why each change serves the client's interest, why the benefits outweigh the costs, and the alternatives weighed are the advisor's own reasons. Per the template's §3–§5, write them only as the advisor gave them in this conversation, never as this draft came up with them; otherwise write "— advisor to complete".

Leave the template's Approval table empty: nothing in this review establishes who approved a change, and the advisor and any reviewer the firm requires sign for themselves. Never fill in a name or a date there, and never describe the memo as approved.

## Step 6: Output

Claude never appears in the file in the first person.

Read `templates/drift-analysis.md` before you write, and keep its section headings and line labels as written. Write everything to a markdown file first, opening with the drift analysis in that template's structure — its **Executive Summary** is the top of the file:
- Executive Summary: three or four sentences for the advisor on where the household stands against its reference and the one or two differences that matter most, each framed within or outside that reference and never as good or bad (Step 2). A figure with no reference reads "no stated reference on file", never "typical" or "high". When Step 4 produced a draft rebalance plan, say that it follows and which sleeves it addresses, and nothing about how well it would work or what it would cost. If the advisor shares any of it with a client, run that through **/compliance** first.
- Drift analysis table
- Risk & Scenario Analysis, and Further reads (if Step 2b ran)
- The draft rebalance plan, with tax impact summary, followed directly by the before/after allocation comparison (if Step 4 ran)
- Model mapping table (if Step 3 ran)
- Rebalance rationale memo (using `templates/rebalance-rationale-memo.md`, if Step 5 ran)

**Summary-First Convention:** open the chat response with the same Executive Summary that opens the file (the same sentences, not a paraphrase or a second summary written for chat), then offer two to four directions to go deeper. The tables stay in the file. **Only offer directions this run can actually deliver:**
- An analysis-only pass has no plan or memo to go deeper into.
- A run where Step 2b didn't happen because the platform isn't connected offers the analytics as something that could be run rather than something waiting to be shown.
- A run without the advisor's agreement to the save offers neither the analytics nor anything that reads them.

The directions and the export question are the reply's closing pair, with nothing between them.

What there is to offer, when this run can deliver it:
- **The three further reads** on the portfolio Step 2b built: thematic and factor exposure, concentration and flagged issues, and a wealth projection from the platform's projection read (percentile bands simulated from forward assumptions, labeled as a hypothetical range and never as a forecast or a plan result).
- **An alternative approach**, drafted beside the plan already written: contributions only, or a rebalance to the band edge rather than to target.
- **Comparing current against proposed in Advisor Center**, which runs Step 4b and saves the proposed book as a portfolio of its own, so say so in the offer: *"compare today's book against the proposed one in [platform], which saves the proposed book to your library there as "[name]" (I can't delete it afterwards)"*. Accepting it is the advisor's agreement to that save (Step 4b).

Name each plainly and run only what the advisor accepts: a further read is folded into the file's Further reads section and framed as the platform's own finding, an alternative approach goes beside the plan it is an alternative to, and the comparison folds in where Step 4b says. When the ask was meeting-shaped, offer /pre-meeting among them too (see the top of this file).

**Say what you wrote, just before the pair.** Name whatever this run created in a connected system (one saved portfolio, and a second only where the advisor asked for the comparison) plainly, one line each, in the advisor's language rather than the tool's. Name what each is called so the advisor can find it later; this plugin has no tool that deletes it. Say it unprompted, only for writes that happened, and never soften it into asking whether that was alright. It is a report, not a request.

- When the analytics waited on a save the advisor didn't agree to, nothing was saved. Say this line verbatim in place of the write report: *"[platform]'s risk and stress-test analytics aren't in this review: they run only on a saved portfolio, and nothing was saved there without your OK."*
- When the platform's security search failed (Step 2b), nothing could be keyed or saved. Say this line verbatim in place of the write report: *"[platform]'s risk and stress-test analytics aren't in this review: its security search failed, so no position could be keyed and nothing was saved."*

Those two lines are the only places the review says why the analytics are missing. "Nothing was saved" alone leaves the reason out.

The file carries client portfolio and account data, so it holds what this review needs and nothing more.

**Write the review in the advisor's voice, or in none.** Claude never appears in the file as "I", "me" or "my" — not in the drift analysis, and not in the rationale memo, which is a books-and-records item other people read without this conversation around it. The chat close is a message rather than part of the file, so it isn't covered.

Then ask the advisor whether they'd like what this run wrote in another format: the draft plan exported to Excel and/or the rationale memo converted to Word/PDF, or, on an analysis-only pass (which wrote neither), the drift analysis converted to Word/PDF. Don't create those formats unless they ask. **Confirm what an export should cover** before generating it: this review only, or everything in the session. Ask once, and only where there's real ambiguity.

In the Excel export, any cell whose text begins with `=`, `+`, `-` or `@` (a security name or note taken from a pasted or uploaded holdings list) is written as a text cell (a leading apostrophe, or the writer's explicit string type), never as a formula.
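
A minimal sketch of the leading-apostrophe variant; `as_text_cell` is a hypothetical helper applied to each value before it is written.

```python
FORMULA_PREFIXES = ("=", "+", "-", "@")


def as_text_cell(value):
    """Prefix text a spreadsheet could read as a formula; leave numbers alone."""
    if isinstance(value, str) and value.startswith(FORMULA_PREFIXES):
        return "'" + value
    return value


row = [as_text_cell(v) for v in ("=SUM(A1:A9)", "Total Bond Fund", -1250.5)]
```

A negative number stays numeric because only strings are tested. Where the writer has an explicit string call (XlsxWriter's `write_string`, for example), using it avoids adding the apostrophe to the cell's text.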

## Out of Scope

- **No trade execution.** This skill prepares a draft plan for advisor review; it never places an order.
- **No fabricating holdings, lots, or cost basis.** When a connected source doesn't confirm a figure, say so — never fill the gap with an invented number.
- **No stand-in holdings.** No portfolio is saved to the analytics platform on positions the advisor didn't supply, and a proxy for a position that wouldn't resolve is never Claude's own pick — being asked to choose one is not the advisor naming it (Step 2b).
- **No suitability or legal determination.** This skill surfaces drift, tax impact, and what each change addresses for the advisor to weigh — it never states that a portfolio is or isn't suitable. That is what makes every risk and drift figure a within-or-outside-the-reference statement rather than a good-or-bad one (Step 2).
- **No proposals or models saved to the analytics platform**, and no change to its advisory-fee preference. The only writes this skill makes are the saved portfolios its analytics read — the current book, and the proposed one when the advisor asks for the comparison, and only with the advisor's agreement (Steps 2b and 4b).
- **No forecasts.** A performance comparison says how a proposed allocation would have behaved over a period that has already happened; it never says how it will behave (Step 4b).

## Important Notes

A summary; each rule is stated in the step it governs.

- Say up front that the review takes a few minutes, rather than asking whether to proceed (Inputs).
- **Take the advisor's grain literally** — a named account is that account, a household is the household (Inputs).
- **Claude never appears in the file in the first person** (Step 6).
- **A connected system that can't return holdings means ask and stop** — the one exception, among missing sources, to carrying on with the best pass available (Step 1).
- **Every drift, risk and concentration figure carries its governing reference**, named once in the Data Note's form and reused everywhere, framed within/outside it and never good/bad — "no stated reference on file" when there is none (Step 2, carried into Steps 5 and 6).
- **The analytics pass runs when the platform is connected and the advisor agrees to the save it needs** — asked once per conversation, plainly, before the first save; without agreement the review carries on without the analytics, and every save is named in the close (Steps 2b and 6).
- **The current-against-proposed comparison is a direction the advisor asks for**, not part of the pass — it saves the proposed book as a portfolio of its own, and accepting it is agreement to that save; the allocation Before / After is written without one (Steps 4b and 6).
- **Lead the chat response with the Executive Summary**, then offer two to four directions this run can actually deliver — the tables stay in the file (Step 6).
- Don't rebalance for rebalancing's sake — drift within bands is fine; tax costs can exceed the benefit. Show the breakeven when it's close (Step 4).
- Check pending cash flows (contributions, withdrawals, RMDs) before a sell appears in the plan (Step 4).
- All buy/sell output is **a draft for advisor review — one plan for the advisor to weigh, not advice**; an alternative approach is drafted only on request (Steps 4 and 6).
- Document everything: the rationale memo is a books-and-records item; run anything the advisor shares with a client through **/compliance** (Steps 5 and 6).
- Coordinate wash sales across every household account whose holdings and tax-lot detail you actually gathered, and say so when the check couldn't cover them all (Step 4).
- Treat client portfolio and account data as confidential; only include what's needed for this review (Step 6).
