# [Household] — Portfolio Drift Analysis
**Prepared:** [date] · **Advisor:** [name, only as the advisor gave it — otherwise leave this bracket for them] · **Scope:** [analysis only, per advisor request | full rebalance prep — the draft rebalance plan, model mapping and rationale memo follow below]

---

## Executive Summary
[Three or four sentences for the advisor: where the household stands against its reference, and the one or two differences that matter most. Describe each difference as within or outside that reference, never as good or bad; where there is no reference, write "no stated reference on file". Name the reference in the first sentence exactly as the drift table labels it. Where a draft rebalance plan follows, say so in a clause and name the sleeves it addresses, without further detail. Make no suitability call, and state nothing the tables below do not support.]

## Data Note
- **Source and as-of:** [system(s) read, and the as-of date each one states]
- **Household total:** [$ amount] — [how it reconciles: every account and asset-class subtotal ties to it, or which ones do not and by how much]
- **View:** [with or without fund lookthrough, and what that changes in the figures below — or "not applicable"]
- **Analytics subject:** [name and date of the saved portfolio the analytics read; omit when the analytics pass did not run]
- **Performance:** [QTD, YTD, 1yr and 3yr net of fees against the assigned benchmark, as the source states them (a report the advisor uploaded or pasted counts as a source). Write "— pending assigned benchmark" in place of any benchmark return the source does not tie to this household, or "— pending [system]" when nothing connected or supplied gives performance.]
- **Figures computed on:** [$ total and what it excludes: each position proxied or left out at the advisor's direction, by name and value; omit when nothing was excluded]
- **Fee basis:** [only when an included read carries the analytics platform's own advisory-fee assumption: what that assumption is, and how it differs from the net-of-fees performance above. Omit otherwise.]
- **Reference:** [IPS dated [date] | assigned model [name], as of [date] | target bands the advisor supplied — no IPS on file | advisor-selected illustrative model [name] — not a client IPS | stated tolerance captured [date] by [the meeting-intelligence tool or CRM], quoted: "[as stated]" — context only, no within/outside computed from it | stated numeric tolerance captured [date]: "[as stated]" | no stated reference on file] — *every figure below names its reference in exactly this form.*
- [Any earlier figure this pass superseded, and why — or omit this line]
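
[Working aid, left out of the finished analysis: a minimal sketch of the Household total check, which asks whether each set of subtotals ties to the total and, if not, by how much. The `reconcile` helper, the account names and the dollar figures are hypothetical, and it assumes an exact tie with no rounding allowance.]

```python
from decimal import Decimal


def reconcile(household_total, groupings):
    """Hypothetical helper: return {grouping: gap} for subtotals that do not tie."""
    gaps = {}
    for name, subtotals in groupings.items():
        # A negative gap means the subtotals fall short of the household total.
        gap = sum(subtotals.values(), Decimal("0")) - household_total
        if gap != 0:  # assumption: exact tie, no rounding allowance
            gaps[name] = gap
    return gaps


# Hypothetical figures, for illustration only.
total = Decimal("1000000")
groupings = {
    "account": {"IRA": Decimal("400000"), "Taxable": Decimal("600000")},
    "asset class": {
        "Equity": Decimal("650000"),
        "Fixed income": Decimal("300000"),
        "Cash": Decimal("49500"),
    },
}
print(reconcile(total, groupings))  # {'asset class': Decimal('-500')}
```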

## Current Allocation
[source, as of [date]]

| Asset Class | Value | % of Household |
|---|---|---|
| | | |
| **Total** | **[$]** | **100%** |
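
[Working aid, left out of the finished analysis: one way to roll positions up into the table above, assuming each position already carries a single asset class. The `allocation` helper, the one-decimal rounding and the figures are hypothetical.]

```python
from collections import defaultdict
from decimal import Decimal


def allocation(positions):
    """Hypothetical helper: return ({asset_class: (value, pct)}, household_total)."""
    values = defaultdict(Decimal)  # missing keys start at Decimal("0")
    for asset_class, value in positions:
        values[asset_class] += value
    total = sum(values.values(), Decimal("0"))
    # Assumption: percentages shown to one decimal place.
    rows = {
        name: (value, (value / total * 100).quantize(Decimal("0.1")))
        for name, value in values.items()
    }
    return rows, total


# Hypothetical positions, for illustration only.
positions = [
    ("Equity", Decimal("400000")),
    ("Equity", Decimal("250000")),
    ("Fixed income", Decimal("300000")),
    ("Cash", Decimal("50000")),
]
rows, total = allocation(positions)
print(rows["Equity"])  # (Decimal('650000'), Decimal('65.0'))
```

[Rounded rows can sum to slightly more or less than 100%, so the dollar column is the safer one to tie out.]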

**Fund health:** [the platform's flags per holding, as returned, each marked †; omit this line when the analytics pass did not run or returned no flags]

[† flagged by [platform]; not a recommendation. Include this footnote only when a line above carries †.]

## Drift vs. [Reference, labelled exactly as in the Data Note]
[Omit this whole section when the run was only a risk or scenario question with no reference to drift against, just as Before / After is omitted on an analysis-only pass.]
[One line on how the household's sleeves were mapped onto the reference's where they did not match one to one; otherwise omit this line.]

| Asset Class | Target % | Current % | Drift | $ Over/Under |
|---|---|---|---|---|
| | | | | |

[Name any illiquid sleeve outside its band as a pacing signal, not a trade instruction: it cannot be traded back into the band.]
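
[Working aid, left out of the finished analysis: a minimal sketch of the drift table's arithmetic. It assumes drift is current minus target in percentage points, so a positive figure is overweight, and that sleeves are already mapped onto the reference's. The `drift_rows` helper and all figures are hypothetical.]

```python
from decimal import Decimal


def drift_rows(values, targets):
    """Hypothetical helper: values in dollars, targets in percent, keyed by sleeve."""
    unmapped = sorted(set(values) - set(targets))
    if unmapped:
        # Stop rather than silently drop a sleeve the reference does not name.
        raise ValueError(f"map these sleeves onto the reference first: {unmapped}")
    total = sum(values.values(), Decimal("0"))
    rows = {}
    for sleeve, target in targets.items():
        value = values.get(sleeve, Decimal("0"))
        current = value / total * 100
        rows[sleeve] = {
            "current": current,
            "drift": current - target,  # assumption: positive means overweight
            "dollars": value - total * target / 100,
        }
    return rows


# Hypothetical household and reference, for illustration only.
values = {
    "Equity": Decimal("650000"),
    "Fixed income": Decimal("300000"),
    "Cash": Decimal("50000"),
}
targets = {"Equity": Decimal("60"), "Fixed income": Decimal("35"), "Cash": Decimal("5")}
rows = drift_rows(values, targets)
for sleeve, row in rows.items():
    print(f"{sleeve}: {row['drift']:+.1f} pts, {row['dollars']:+,.0f}")
```

[When the targets sum to 100%, the $ Over/Under column should net to zero, which makes a quick check on the table.]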

## Risk & Scenario Analysis
[Analytics pass only. Omit this whole section when that pass did not run: a read that did not happen is omitted, never marked "pending". The same rule applies to each of the three lines below individually. Every figure is the platform's own, quoted rather than recomputed, and paired with the reference the Data Note names.]

**Volatility & risk drivers:** [volatility and the factor, currency, sleeve or position drivers the platform reported. State relative risk as the active leg the platform returned, never as one volatility subtracted from another.] Result: [within/outside] the [reference, or "no stated reference on file"]
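
[Working aid, left out of the finished analysis: why subtracting two volatilities misstates relative risk. This sketch assumes "active leg" means the volatility of portfolio return minus benchmark return; the platform's own definition may differ. Here σp and σb are the portfolio and benchmark volatilities, ρ is their correlation, and the numbers are hypothetical.]

$$
\sigma_{\text{active}} = \sqrt{\sigma_p^2 + \sigma_b^2 - 2\rho\,\sigma_p\sigma_b}
$$

$$
\sigma_p = \sigma_b = 0.12,\ \rho = 0.95 \;\Rightarrow\; \sigma_{\text{active}} = \sqrt{0.00144} \approx 0.038, \qquad \sigma_p - \sigma_b = 0
$$

[The subtraction reports no relative risk where the formula gives about 3.8%; for positive volatilities, the two agree in size only when ρ is 1.]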

**Stress test impact:** [the scenarios the platform reported, worst first, with each one's impact as a fraction and in currency. These are hypothetical shocks on current holdings, not a forecast.] Result: [within/outside] the [reference]
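
[Working aid, left out of the finished analysis: a sketch of ordering scenarios worst first while quoting the platform's figures unchanged. It assumes losses arrive as negative fractions in text form; the `stress_line` helper, scenario names and figures are hypothetical.]

```python
from decimal import Decimal


def stress_line(scenarios):
    """Hypothetical helper: scenarios are (name, fraction_text, currency_text)."""
    # Parse the fraction only to sort; assumption: most negative is worst.
    ordered = sorted(scenarios, key=lambda s: Decimal(s[1]))
    # Emit the original text so nothing is recomputed or re-rounded.
    return "; ".join(f"{name}: {frac} ({cash})" for name, frac, cash in ordered)


# Hypothetical scenarios, for illustration only.
scenarios = [
    ("Scenario A", "-0.08", "-$80,000"),
    ("Scenario B", "-0.21", "-$210,000"),
]
print(stress_line(scenarios))
# Scenario B: -0.21 (-$210,000); Scenario A: -0.08 (-$80,000)
```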

**Allocation vs. closest model:** [the platform's nearest match: name, equity split, risk profile and link. Present it as the platform's match, not as a judgment that the household's split is right.]

## Further Reads
[Include only the reads the advisor accepted: omit any line they did not ask for, and omit the whole section if they accepted none. Each is the platform's own finding, never Claude's.]

**Thematic / factor exposure:** [what the read returned]

**Concentration & flagged issues:** [what the read returned — any fund-health flags it returns go on Current Allocation's Fund health line, marked †, not here]

**Wealth projection:** [the percentile bands the platform returned, nominal and real, over the horizon it used — a hypothetical range simulated from forward assumptions, not a forecast or a plan result]

## Draft Rebalance Plan
[Full rebalance prep only — Step 4's plan table and totals. Omit this section on an analysis-only pass.]

**Tax-advantaged accounts first:** [yes | the household has none]

## Before / After
[Full rebalance prep only, directly after the draft plan — omit this section on an analysis-only pass.]

| Asset Class | Target % | Current % | After Draft Plan % |
|---|---|---|---|
| | | | |
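
[Working aid, left out of the finished analysis: a minimal sketch of the After Draft Plan % column. It assumes the plan's buys and sells net to zero across sleeves (cash included) and ignores taxes, costs and price moves. The `after_plan_pct` helper and the figures are hypothetical.]

```python
from decimal import Decimal


def after_plan_pct(values, net_trades):
    """Hypothetical helper: net_trades are dollars per sleeve, buys positive."""
    zero = Decimal("0")
    if sum(net_trades.values(), zero) != 0:
        # Assumption: the plan neither adds nor withdraws money.
        raise ValueError("draft plan does not net to zero")
    total = sum(values.values(), zero)
    # Include sleeves the plan opens as well as those already held.
    sleeves = set(values) | set(net_trades)
    return {
        s: (values.get(s, zero) + net_trades.get(s, zero)) / total * 100
        for s in sleeves
    }


# Hypothetical household and plan, for illustration only.
values = {
    "Equity": Decimal("650000"),
    "Fixed income": Decimal("300000"),
    "Cash": Decimal("50000"),
}
net_trades = {"Equity": Decimal("-50000"), "Fixed income": Decimal("50000")}
after = after_plan_pct(values, net_trades)
print(f"{after['Equity']:.1f}%")  # 60.0%
```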

**Performance comparison:** [only when the advisor asked for the current-against-proposed comparison and the proposed book was saved: the periods both books have history for, and the difference in performance between the two books. Where a recently added holding narrowed the shared window, say how short it is. This is how the proposed allocation would have behaved over a period that has already happened, not a claim about how it will behave.]
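
[Working aid, left out of the finished analysis: a sketch of how one short history narrows the shared window, assuming the window is the overlap of every holding's continuous date range across both books. The `shared_window` helper, holding names and dates are hypothetical.]

```python
from datetime import date


def shared_window(histories):
    """Hypothetical helper: histories maps holding -> (first_date, last_date)."""
    # The holding with the latest first date sets the start of the window.
    limiter = max(histories, key=lambda name: histories[name][0])
    start = histories[limiter][0]
    end = min(last for _, last in histories.values())
    if start >= end:
        return None  # no overlap, so there is nothing to compare
    return start, end, limiter


# Hypothetical holdings, for illustration only.
histories = {
    "Fund A": (date(2015, 1, 1), date(2024, 12, 31)),
    "Fund B": (date(2023, 7, 1), date(2024, 12, 31)),
}
start, end, limiter = shared_window(histories)
print(start, end, limiter)  # 2023-07-01 2024-12-31 Fund B
```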

## Flags
- **Band breaches:** [each sleeve outside its band, by how much — or "none"]
- **Cash drag:** [cash as % of household against the reference's cash sleeve, and any known reason it is held — or "none"]
- **Concentrated positions (above this review's 10%-of-household flag):** [each position, its % of household, where it is held, and whether it is within or outside the reference ("no stated reference on file" where there is none); or "none"]
- **Style drift within an asset class:** [what and where — or "none identified"]
- **Reference on file:** [IPS last reviewed [date] against the firm's cadence | no IPS or stated risk tolerance on file — figures above are against [the reference] only]
- **Open data-quality items:** [valuation, timing or reconciliation concerns a reviewer should know before relying on these numbers — or "none identified"]
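
[Working aid, left out of the finished analysis: a minimal sketch of the two numeric flags above, band breaches and concentrated positions. The 10% threshold comes from this review; treating band edges as within, and adding a position up across accounts before testing it, are assumptions. The helpers, symbols and figures are hypothetical.]

```python
from collections import defaultdict
from decimal import Decimal


def band_breaches(current_pct, bands):
    """Hypothetical helper: points beyond the band, positive above, negative below."""
    breaches = {}
    for sleeve, (low, high) in bands.items():
        pct = current_pct[sleeve]
        if pct > high:  # assumption: a value on the edge counts as within
            breaches[sleeve] = pct - high
        elif pct < low:
            breaches[sleeve] = pct - low
    return breaches


def concentrated(positions, household_total, threshold=Decimal("10")):
    """Hypothetical helper: return {symbol: (pct, accounts)} above the threshold."""
    values, accounts = defaultdict(Decimal), defaultdict(set)
    for symbol, account, value in positions:
        values[symbol] += value  # assumption: sum across accounts first
        accounts[symbol].add(account)
    flagged = {}
    for symbol, value in values.items():
        pct = value / household_total * 100
        if pct > threshold:  # strictly above, so exactly 10% is not flagged
            flagged[symbol] = (pct, sorted(accounts[symbol]))
    return flagged


# Hypothetical inputs, for illustration only.
current = {"Equity": Decimal("65"), "Fixed income": Decimal("30")}
bands = {
    "Equity": (Decimal("57"), Decimal("63")),
    "Fixed income": (Decimal("30"), Decimal("40")),
}
positions = [
    ("XYZ", "IRA", Decimal("70000")),
    ("XYZ", "Taxable", Decimal("50000")),
    ("ABC", "Taxable", Decimal("100000")),
]
breaches = band_breaches(current, bands)
flags = concentrated(positions, Decimal("1000000"))
print(breaches)  # {'Equity': Decimal('2')}
print(list(flags))  # ['XYZ']
```

[Neither XYZ lot reaches 10% alone; only the household-level sum does.]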

---
*[Analysis only, per advisor request — model mapping, the draft rebalance plan and the rationale memo were not run this pass. | The model mapping and the rationale memo follow.] Run client-facing excerpts through /compliance before sharing. For internal use.*
