# Rebalance Rationale Memo
**Client/Household:** [name] · **Date:** [date] · **Advisor:** [name, only as the advisor gave it; otherwise leave this bracket for the advisor to fill in] · **Prepared by:** [Claude draft, for advisor review]

## 1. Client Objective & IPS Reference
- Stated objective / risk profile: [e.g., Moderate Growth, 70/30, ±5% bands]
- IPS dated: [date] · Last review: [date]
- **Governing reference for the figures below:** [named exactly as the drift analysis's Data Note labels it]

## 2. Trigger for Action
- [ ] Allocation drift beyond IPS bands
- [ ] Cash to deploy / withdrawal to fund
- [ ] Tax-loss harvesting opportunity
- [ ] Model change / strategy update
- [ ] Client-directed request

Details: [what drifted, by how much, and why (market movement, flows, etc.)]

## 3. Adjustments & Rationale
| Account | Action | Security | Amount | What it addresses | Advisor's rationale (why this serves the client's interest) |
|---|---|---|---|---|---|
| | | | | [from the draft plan's "What it addresses" entry] | [only as the advisor stated it in this conversation; otherwise "— advisor to complete"] |

## 4. Tax & Cost Considerations
- Tax-advantaged accounts rebalanced first: [yes | the household has none]
- Estimated realized gains/losses (short-term / long-term): [ST amount / LT amount]
- Wash sale check performed across household accounts: [yes | no; add notes]
- Transaction costs: [amount]
- Why benefits outweigh costs: [only as the advisor stated it in this conversation; otherwise "— advisor to complete"]

## 5. Alternatives Considered
[List only approaches the advisor actually weighed and set aside, with the reason for each. Examples, where the advisor considered them: a rebalance funded from new contributions, a partial rebalance to the band edge, or deferring to the next tax year. Never list an alternative this draft invented on the advisor's behalf. If nothing has been weighed yet, write "— advisor to complete".]

## 6. Client Restrictions Honored
[ESG screens, concentrated/legacy positions, lockups, other; or "none on file"]

## 6a. Open Data-Quality Items
[Any valuation, timing, or reconciliation concerns flagged during Step 1 that a reviewer should know about before relying on this memo's numbers; or "none identified"]

## 7. Approval
| Role | Name | Date |
|---|---|---|
| Advisor | | |
| [Reviewer / CCO if required] | | |

---
*Retain per firm books-and-records policy (SEC Rule 204-2 under the Investment Advisers Act of 1940).*
